# Claude Managed Agents cookbooks

Claude Managed Agents (CMA) is Anthropic's hosted runtime for stateful,
tool-using agents. You define an agent and a sandboxed environment once,
then run them in sessions that persist files, tool state, and conversation
across turns. These notebooks show that workflow end to end.

## MongoDB on Managed Agents

Want to give an agent a real database for retrieval, for graph traversal,
and as its system of record?
**[`CMA_with_mongodb_atlas.ipynb`](CMA_with_mongodb_atlas.ipynb)**
is the consolidated cookbook. It covers three ways to connect MongoDB to a
managed agent (and where the credential lives on each path), the four
retrieval patterns (vector / full-text / hybrid / graph) as building blocks
you can lift into your own code, and an end-to-end human-in-the-loop
fraud-review agent with Atlas as the system of record and audit backbone.
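
The hybrid pattern merges the vector and full-text result lists with
reciprocal rank fusion (RRF). Here is a minimal sketch of that merge in plain
Python, assuming each search has already returned document IDs in rank order.
The function name, the sample IDs, and the constant `k = 60` (a common
default) are illustrative assumptions, not the notebook's code.

```python
from collections import defaultdict


def reciprocal_rank_fusion(rankings, k=60):
    """Hypothetical helper: merge ranked ID lists by summing 1 / (k + rank)."""
    scores = defaultdict(float)
    for ranking in rankings:
        for rank, doc_id in enumerate(ranking, start=1):
            scores[doc_id] += 1.0 / (k + rank)
    # Highest fused score first; ties fall back to ID order for stable output.
    return sorted(scores, key=lambda doc_id: (-scores[doc_id], doc_id))


# Assumed sample results, best match first.
vector_hits = ["txn_7", "txn_2", "txn_9"]
text_hits = ["txn_2", "txn_4", "txn_7"]

fused = reciprocal_rank_fusion([vector_hits, text_hits])
print(fused)  # ['txn_2', 'txn_7', 'txn_4', 'txn_9']
```

RRF uses only rank positions, so vector similarity scores and full-text
relevance scores never need to be put on the same scale.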

## Applied cookbooks

- **[data_analyst_agent.ipynb](data_analyst_agent.ipynb)** builds an
  analyst that turns a CSV into a narrative HTML report using pandas
  and plotly. You'll configure an environment and agent, mount a
  dataset, stream the run, and retrieve the generated artifacts.
- **[slack_data_bot.ipynb](slack_data_bot.ipynb)** wraps that agent in
  a Slack bot. Mention it with a CSV to get the report in-thread;
  replies continue the same session.
- **[sre_incident_responder.ipynb](sre_incident_responder.ipynb)** puts
  Managed Agents on the on-call path: a pager alert starts a session,
  the agent investigates and opens a PR, then pauses for human
  approval before merging. You'll wire the alert webhook, attach a
  Skill and custom tools, and review the full run in the Console.
- **[CMA_agent_security_review.ipynb](CMA_agent_security_review.ipynb)**
  builds a review system for finished agent sessions. You'll describe
  each agent's limits, turn Managed Agents sessions, Messages API logs,
  or Agent SDK logs into transcripts, have Claude review each session
  in a dynamic workflow, and get a ranked report with quoted evidence.
- **[CMA_dreaming_with_a_dynamic_workflow.ipynb](CMA_dreaming_with_a_dynamic_workflow.ipynb)**
  builds a small working "dream", a job that turns past sessions into
  memory. You'll export an agent's finished sessions as transcripts,
  have a dynamic workflow distill them into a wiki-style memory store
  that future sessions mount read-only, and run the job every night
  from cron.
- **[CMA_review_pull_requests.ipynb](CMA_review_pull_requests.ipynb)**
  finds, proves, and fixes the bugs in a pull request. You'll give each
  step its own agent with only the built-in tools it needs, mount both
  versions of the code as session resources, cap each session with a
  budget, and prove each bug through a custom tool that your code
  answers with a clean test run. The Agent SDK version is
  [pr_review_crew.ipynb](../claude_agent_sdk/pr_review_crew/pr_review_crew.ipynb),
  and the full app is in
  [claude-quickstarts](https://github.com/anthropics/claude-quickstarts/tree/main/pr-review-crew).
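
For the Slack bot's replies to continue the same session, the app needs a
mapping from each thread to its session. One way to sketch that mapping,
relying on Slack giving each reply a `thread_ts` equal to its parent
message's `ts`. `ThreadSessions` and `fake_create_session` are hypothetical
stand-ins, not the notebook's code or the Managed Agents SDK.

```python
import itertools


class ThreadSessions:
    """Hypothetical in-memory map from a Slack thread to a session ID."""

    def __init__(self, create_session):
        self._create_session = create_session
        self._sessions = {}

    def session_for(self, channel, ts, thread_ts=None):
        # A top-level mention starts a thread keyed by its own ts;
        # replies carry the parent's ts as thread_ts and reuse that key.
        key = (channel, thread_ts or ts)
        if key not in self._sessions:
            self._sessions[key] = self._create_session()
        return self._sessions[key]


_counter = itertools.count(1)


def fake_create_session():
    """Assumption: stands in for the real session-creation call."""
    return f"session_{next(_counter)}"


threads = ThreadSessions(fake_create_session)
first = threads.session_for("C1", ts="100.1")
reply = threads.session_for("C1", ts="100.9", thread_ts="100.1")
other = threads.session_for("C1", ts="200.1")
print(first, reply, other)  # session_1 session_1 session_2
```

An in-memory dict loses the mapping on restart, so a deployed bot would
likely keep it in a database.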

## Guided tutorials

These end-to-end tutorials teach the Managed Agents API surface
through realistic workflows. There's no strict reading order,
but `CMA_iterate_fix_failing_tests.ipynb` is a good entry point:
it introduces every API shape the others build on.

| Notebook | What it teaches |
| --- | --- |
| [`CMA_iterate_fix_failing_tests.ipynb`](CMA_iterate_fix_failing_tests.ipynb) | Do → observe → fix loop on a failing test suite. The entry-point notebook: introduces agent / environment / session, file mounts, and the streaming event loop through the lens of getting a buggy package to green. |
| [`CMA_orchestrate_issue_to_pr.ipynb`](CMA_orchestrate_issue_to_pr.ipynb) | Issue → fix → PR → CI → review → merge through a mock `gh` CLI. Multi-turn steering, mid-chain recovery from a CI failure and a review comment. Sidebar shows how to swap the file mount for a `github_repository` resource against a real repo. |
| [`CMA_explore_unfamiliar_codebase.ipynb`](CMA_explore_unfamiliar_codebase.ipynb) | Grounding in an unfamiliar codebase, with a planted stale-doc trap. Sidebar shows how to add resources to a running session via `sessions.resources.add`. |
| [`CMA_gate_human_in_the_loop.ipynb`](CMA_gate_human_in_the_loop.ipynb) | Human-in-the-loop expense approval via custom-tool `decide()` / `escalate()`. Covers the custom-tool round-trip pattern, the `requires_action` idle bounce, and parallel-tool-call dedupe. |
| [`CMA_with_mongodb_atlas.ipynb`](CMA_with_mongodb_atlas.ipynb) | **MongoDB Atlas** end to end: three connection paths (host-side custom tool, self-hosted sandbox, self-hosted MCP), the four retrieval patterns (vector / full-text / RRF hybrid / `$graphLookup`), and a human-in-the-loop fraud-review agent that records decisions and an append-only audit trail in the same cluster. Pauses on risky cases via the `requires_action` gate; shows an auto-resolving gate for CI and the webhook handoff for production. |
| [`CMA_prompt_versioning_and_rollback.ipynb`](CMA_prompt_versioning_and_rollback.ipynb) | Server-side prompt versioning: create v1, evaluate against a labelled test set, ship v2, detect a regression, roll back by pinning sessions to version 1. Covers `agents.update`, version pinning on `sessions.create`, and where the review gate moves when prompts are not code. |
| [`CMA_operate_in_production.ipynb`](CMA_operate_in_production.ipynb) | Production setup: MCP toolsets, vaults for per-end-user credentials, the `session.status_idled` and `session.budget_reached` webhook patterns for human-in-the-loop review and cost supervision without long-lived connections, `inference_geo` pinning for data residency, and the resource lifecycle CRUD verbs. |
| [`CMA_remember_user_preferences.ipynb`](CMA_remember_user_preferences.ipynb) | Memory stores: a shopping agent that learns a customer's preferences in one session and recalls them in the next. Covers `memory_stores.create`, the `resources` attachment with per-attachment `instructions`, inspecting and seeding memories from your own application, and combining a per-customer read-write store with a brand-wide read-only store. |
| [`CMA_coordinate_specialist_team.ipynb`](CMA_coordinate_specialist_team.ipynb) | Heterogeneous team via the `multiagent` coordinator config: a coordinator runs three specialists (web-search researcher, file-reading librarian, rules-based pricer) with scoped toolsets to assemble a sales proposal. Covers the `multiagent` field, the `thread_created` / `thread_message_received` event types, why per-role tool scoping matters, and an `advisor` roster entry the coordinator consults before writing. |
| [`CMA_watch_subagents_live.ipynb`](CMA_watch_subagents_live.ipynb) | A curriculum-planning team you can watch in real time. Covers per-thread `event_deltas` so subagent text streams live, `initial_events` on session create, per-agent model `effort` as a cost lever, and versionless `agents.update`. Builds on the coordinate-specialist-team shapes. |
| [`CMA_plan_big_execute_small.ipynb`](CMA_plan_big_execute_small.ipynb) | Orchestrator-pattern economics: a frontier orchestrator delegates the token-heavy web reading to cheap parallel workers, measured against a control in which the frontier model works alone with the same rigor. Covers per-thread `usage.list_cost` metering and a session `budget` as the fan-out guardrail. |
| [`CMA_verify_with_outcome_grader.ipynb`](CMA_verify_with_outcome_grader.ipynb) | Build a grade-and-revise loop with Outcomes: a writer drafts a cited research brief, a stateless grader fetches every URL and checks every quote against a rubric, and feedback drives revisions until the brief passes. Covers `user.define_outcome`, the `span.outcome_evaluation_*` events, and how to write a rubric the grader can act on. |
| [`CMA_consult_an_advisor.ipynb`](CMA_consult_an_advisor.ipynb) | A mid-tier working agent that consults a stronger model mid-turn via an `advisor` roster entry. Covers the `{"type": "advisor"}` entry in `multiagent.agents`, the `anthropic.advisor` thread lifecycle on the primary stream, per-consultation cost from the advisor thread's `usage`, and the redacted delivery arm. |
| [`CMA_cap_session_spend.ipynb`](CMA_cap_session_spend.ipynb) | Enforced spend ceiling on one session. Covers the `budget` field on `sessions.create`, the `session.usage` snapshot events and `usage.list_cost`, the `budget_reached` pause, and raising, lowering, and removing the cap with `sessions.update`. |
| [`CMA_use_skills_from_a_repo.ipynb`](CMA_use_skills_from_a_repo.ipynb) | Skills discovered from a mounted repository's root `.claude/skills/` at session start, with no `skills` field on the agent. Covers the layout the scanner expects, the read-then-follow protocol, and the lifecycle rules (skill cap, single scan, lazy nested discovery). |
| [`CMA_pin_inference_geo.ipynb`](CMA_pin_inference_geo.ipynb) | Data residency on the agent definition: `model.inference_geo` pinning, where the pin is enforced, its interplay with the workspace `allowed_inference_geos` policy, and a one-session geography override with `agent_with_overrides`. |
| [`CMA_agent_security_review.ipynb`](CMA_agent_security_review.ipynb) | After-the-fact security review of finished agent sessions. Describe what each agent may do, turn Managed Agents sessions, Messages API logs, or Agent SDK logs into transcripts, and flag what looks off with rules in code. Then have Claude review each session in a dynamic workflow (your code checks its custom tool calls) and act on a ranked report with quoted evidence. Parts 1 and 2 run offline. |
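
The rollback step in the prompt-versioning tutorial comes down to a
comparison: score both versions on the labelled set, then decide which one
new sessions should pin. A minimal offline sketch of that decision follows.
The helper names, the toy tickets, and the two keyword classifiers that stand
in for agent versions are all assumptions for illustration.

```python
def accuracy(predict, labelled):
    """Fraction of (text, label) pairs that predict() gets right."""
    return sum(predict(text) == label for text, label in labelled) / len(labelled)


def version_to_pin(scores, baseline, candidate, tolerance=0.0):
    """Hypothetical gate: keep the candidate unless it regresses past tolerance."""
    if scores[candidate] < scores[baseline] - tolerance:
        return baseline
    return candidate


# Assumed toy test set; a real one would hold your labelled inputs.
labelled = [
    ("refund please", "billing"),
    ("app crashes", "bug"),
    ("charged twice", "billing"),
    ("login fails", "bug"),
]

# Stand-ins for running each agent version; v2 misses the "charged" case.
versions = {
    1: lambda t: "billing" if "refund" in t or "charged" in t else "bug",
    2: lambda t: "billing" if "refund" in t else "bug",
}

scores = {v: accuracy(fn, labelled) for v, fn in versions.items()}
pinned = version_to_pin(scores, baseline=1, candidate=2)
print(scores, pinned)  # {1: 1.0, 2: 0.75} 1
```

The chosen number is what you would pin on `sessions.create`; see the
notebook for the exact field.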

The streaming event loop is walked through line by line in the
iterate notebook and then factored into
`utilities.stream_until_end_turn` so the other notebooks can
import it instead of repeating the `match ev.type:` block. The
gate notebook and the MongoDB cookbook are the exceptions: they keep
the loop inline because custom-tool agents need to handle
`requires_action` idle bounces in addition to `end_turn`, which
the helper doesn't cover.

## Getting started

Set `ANTHROPIC_API_KEY` in your environment, then open
`data_analyst_agent.ipynb` in Jupyter and run the cells top to
bottom. Each notebook installs its own dependencies and prompts
for any credentials it needs. The real-repo sidebar in
`CMA_orchestrate_issue_to_pr.ipynb`, the vault-backed MCP example
in `CMA_operate_in_production.ipynb`, and
`CMA_use_skills_from_a_repo.ipynb` also need `GITHUB_TOKEN` set (a
fine-grained personal access token with public-repo read access is
enough). The MongoDB cookbook in `CMA_with_mongodb_atlas.ipynb`
needs `MONGO_URI` set to an Atlas SRV connection string (a free M0
cluster works). A provider key (`MDB_ATLAS_API_KEY` or
`VOYAGE_API_KEY`) is optional and only enables the live-embedding
and reranker paths.
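
To check these variables before opening a notebook, a small preflight
sketch like the one below may help. The variable and notebook names come from
the paragraph above; `missing_vars` is a hypothetical helper that does not
ship with the cookbooks, and it skips the optional provider keys.

```python
import os

# Extra variables per notebook. For the first two, GITHUB_TOKEN is needed
# only by the sidebar and the vault-backed MCP example, respectively.
EXTRA_VARS = {
    "CMA_orchestrate_issue_to_pr.ipynb": ["GITHUB_TOKEN"],
    "CMA_operate_in_production.ipynb": ["GITHUB_TOKEN"],
    "CMA_use_skills_from_a_repo.ipynb": ["GITHUB_TOKEN"],
    "CMA_with_mongodb_atlas.ipynb": ["MONGO_URI"],
}


def missing_vars(notebook, env=None):
    """Hypothetical helper: list required variables that are unset or empty."""
    env = os.environ if env is None else env
    required = ["ANTHROPIC_API_KEY", *EXTRA_VARS.get(notebook, [])]
    return [name for name in required if not env.get(name)]


# A fixed mapping stands in for the real environment in this example.
demo_env = {"ANTHROPIC_API_KEY": "placeholder"}
print(missing_vars("CMA_with_mongodb_atlas.ipynb", demo_env))  # ['MONGO_URI']
```

Call it without the second argument to check your actual environment.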

All cookbook fixture data (input CSVs and supporting assets for
the applied cookbooks, plus the planted-trap fixtures the guided
tutorials read from) lives under `example_data/`. See
[`example_data/OVERVIEW.md`](example_data/OVERVIEW.md) for the
directory map.

## Runnable apps

This directory holds notebooks. Full apps built on Managed Agents, such as
the Slack and Linear bots, the Sentry triage agent, the road trip planner,
the MCP server, and the self-hosted sandbox variants that used to live here,
are in
[claude-quickstarts/managed-agents](https://github.com/anthropics/claude-quickstarts/tree/main/managed-agents).
